---
allowed-tools: Bash(git add:*), Bash(git status:*), Bash(git commit:*)
description: Create a git commit
---

## Context

- Current git status: !`git status`
- Current git diff (staged and unstaged changes): !`git diff HEAD`
- Current branch: !`git branch --show-current`
- Recent commits: !`git log --oneline -10`

## Your task

Based on the changes above, create a single git commit.

You can call multiple tools in a single response. Stage the changes and create the commit in one message. Do not use any other tools or take any other action. Do not send any text or messages besides these tool calls.
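
For reference only, here is a minimal sketch of the stage-then-commit order, using only `git add` and `git commit` from the allowed tools. The `stage_and_commit` wrapper and the `COMMIT_MESSAGE` variable are hypothetical names introduced for illustration; in practice, the two `git` commands are what the tool calls run.

```shell
# Hypothetical wrapper: stage the given paths, then create one commit.
# Assumption: COMMIT_MESSAGE (hypothetical) holds the commit message.
stage_and_commit() {
  # "--" ends option parsing, so paths starting with "-" are treated as files.
  # "&&" skips the commit if staging fails.
  git add -- "$@" &&
    git commit -m "$COMMIT_MESSAGE"
}
```

For example, with a hypothetical path and message: `COMMIT_MESSAGE="Fix typo in README" stage_and_commit README.md`. Because `git commit` receives no paths, the commit also includes anything that was already staged.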
