---
allowed-tools: Edit, Bash(git add:*), Bash(git commit:*)
description: Generate changelog for a new release version
---

You are updating the changelog for the new release.

Add a section for the new version to CHANGELOG.md, directly below the '# Changelog' heading and above all earlier releases.
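
The intended placement can be illustrated with a minimal shell sketch. It assumes the heading line is exactly `# Changelog` and is followed by a blank line. The helper name `insert_section` and the variable `section_file` are hypothetical, and the Edit tool can make the same change directly.

```shell
# Hypothetical helper: reads a changelog on stdin and prints it with the
# contents of the file named by section_file placed right after the heading.
# Assumption: the heading line is exactly "# Changelog".
insert_section() {
  awk -v section="$section_file" '
    { print }                              # copy every original line
    !inserted && /^# Changelog$/ {
      print ""                             # blank line below the heading
      while ((getline line < section) > 0) print line
      inserted = 1                         # only act on the first match
    }
  '
}
```

For example, with the new section saved in a hypothetical `new-section.md`: `section_file=new-section.md; insert_section < CHANGELOG.md > CHANGELOG.tmp && mv CHANGELOG.tmp CHANGELOG.md`.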

Review the commits and merged pull requests since the last release, and use them to write the changelog entries for the new version. Follow the existing format in CHANGELOG.md, with sections such as:
- Breaking Changes (if any)
- New Features
- Bug Fixes
- Documentation
- Internal/Other Changes
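
One way to collect the changes to review is sketched here, assuming each release is marked with a git tag. The helper name `changes_since_last_release` is hypothetical. `git describe` and `git log` are not in the `allowed-tools` list, so running them may require separate approval.

```shell
# Hypothetical helper: prints one commit subject per line, newest first.
# Assumption: the most recent tag reachable from HEAD marks the last release.
changes_since_last_release() {
  last_tag=$(git describe --tags --abbrev=0) || return 1
  # "tag..HEAD" selects commits reachable from HEAD but not from the tag.
  git log --format='%s' "${last_tag}..HEAD"
}
```

Adding `--merges` to the `git log` call limits the output to merge commits. That can help identify pull requests, but it misses any that were squashed or rebased.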

Include only the sections that have at least one matching change. Write clear descriptions that focus on the effect each change has on users.
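
A rough first draft can be produced by sorting commit subjects into these sections and skipping the empty ones. This sketch assumes Conventional Commits style prefixes (`feat:`, `fix:`, `docs:`, and an exclamation mark before the colon for breaking changes) and `###` section headings. The helper name `draft_sections` is hypothetical.

```shell
# Hypothetical helper: reads commit subjects on stdin and prints draft sections.
# Assumptions: Conventional Commits prefixes and "###" section headings.
draft_sections() {
  awk 'BEGIN {
    n = split("Breaking Changes,New Features,Bug Fixes,Documentation,Internal/Other Changes", title, ",")
    while ((getline line) > 0) {
      if (line == "") continue
      # Pick a section from the prefix; an optional (scope) is allowed.
      if (line ~ /^[a-z]+(\([^)]*\))?!:/) i = 1
      else if (line ~ /^feat(\([^)]*\))?:/) i = 2
      else if (line ~ /^fix(\([^)]*\))?:/) i = 3
      else if (line ~ /^docs(\([^)]*\))?:/) i = 4
      else i = 5
      # Drop the prefix and append the rest as a bullet.
      sub(/^[a-z]+(\([^)]*\))?!?: */, "", line)
      body[i] = body[i] "- " line "\n"
    }
    # Print only the sections that received at least one entry.
    for (i = 1; i <= n; i++)
      if (i in body) printf "### %s\n\n%s\n", title[i], body[i]
  }'
}
```

The output is only a starting point: commit subjects usually need rewording before they read as user-focused entries.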

After updating CHANGELOG.md, stage it and commit it with the message "docs: update changelog for v{new_version}".
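
A minimal sketch of this step, using only the two git commands in `allowed-tools`. It assumes a shell variable `new_version` holds the version without a leading `v`. The helper name `commit_changelog` is hypothetical.

```shell
# Hypothetical helper: stages and commits the changelog.
# Assumption: new_version is set and has no leading "v".
commit_changelog() {
  git add CHANGELOG.md &&
    # The trailing path limits the commit to CHANGELOG.md.
    git commit -m "docs: update changelog for v${new_version}" -- CHANGELOG.md
}
```

Passing the path to `git commit` keeps unrelated staged files out of the changelog commit.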
